# typescript-lsp

TypeScript/JavaScript language server for Claude Code. Provides code intelligence features such as go-to-definition, find references, and error checking.

## Supported Extensions

`.ts`, `.tsx`, `.js`, `.jsx`, `.mts`, `.cts`, `.mjs`, `.cjs`
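
To see which files in a project match these extensions, a minimal sketch like this one may help. `list_supported_files` is a hypothetical helper, not part of the plugin, and skipping `node_modules` is an assumption that only your own sources are of interest.

```bash
# Hypothetical helper: print regular files whose extension is supported.
list_supported_files() {
  # Assumption: dependencies are not of interest, so node_modules is pruned.
  find "${1:-.}" -name node_modules -prune -o -type f \( \
    -name '*.ts' -o -name '*.tsx' -o -name '*.js' -o -name '*.jsx' -o \
    -name '*.mts' -o -name '*.cts' -o -name '*.mjs' -o -name '*.cjs' \
  \) -print
}

# Search the current directory.
list_supported_files .
```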

## Installation

Install the TypeScript language server and the `typescript` package it relies on globally via npm:

```bash
npm install -g typescript-language-server typescript
```

Or with Yarn Classic (v1; `yarn global` is not available in Yarn 2 and later):

```bash
yarn global add typescript-language-server typescript
```
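
A global install can succeed while its executables are still not on `PATH`. This minimal sketch checks for them, assuming the server is launched by its command name, `typescript-language-server`. `check_on_path` is a hypothetical helper, and `tsc` is the compiler shipped with the `typescript` package.

```bash
# Hypothetical helper: report whether each command resolves on PATH.
# Returns non-zero if any command is missing.
check_on_path() {
  local rc=0 cmd
  for cmd in "$@"; do
    if command -v "$cmd" >/dev/null 2>&1; then
      echo "found: $cmd"
    else
      echo "missing: $cmd"
      rc=1
    fi
  done
  return "$rc"
}

# Assumption: the server must be reachable by name on PATH.
check_on_path typescript-language-server tsc ||
  echo "Add your global bin directory to PATH."
```

If a command is missing, look for it in the `bin` directory under `npm prefix -g` (the prefix itself on Windows), or in the directory printed by `yarn global bin`.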

## More Information

- [typescript-language-server on npm](https://www.npmjs.com/package/typescript-language-server)
- [GitHub Repository](https://github.com/typescript-language-server/typescript-language-server)
